# Slack × Claude Managed Agents bridge

Stateless webhook bridge: Slack `app_mention` → Managed Agents session (with routing metadata) → `session.status_idled` webhook → `chat.postMessage` in-thread.
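
The bridge can stay stateless because the Slack reply target travels in the session's metadata. Here is a minimal sketch of that round trip, assuming string key/value metadata. The metadata keys (`slack_channel`, `slack_thread_ts`) are the ones the bridge uses; both helper names are hypothetical, so check `src/` for the real ones.

```typescript
// Subset of a Slack `app_mention` event needed for routing.
interface AppMention {
  channel: string;
  ts: string;
  thread_ts?: string; // present only when the mention is inside a thread
}

// Assumption: session metadata is a flat string map.
type Metadata = Record<string, string>;

// Arguments for Slack `chat.postMessage`.
interface PostMessageArgs {
  channel: string;
  thread_ts: string;
  text: string;
}

// Hypothetical helper, inbound leg: record where the reply should go.
function routingMetadata(event: AppMention): Metadata {
  return {
    slack_channel: event.channel,
    // Reply in the existing thread, or start one under the mention itself.
    slack_thread_ts: event.thread_ts ?? event.ts,
  };
}

// Hypothetical helper, outbound leg: given the webhook type and the retrieved
// session's metadata, return the Slack reply, or null to ignore the event.
function replyFor(
  eventType: string,
  metadata: Metadata,
  text: string,
): PostMessageArgs | null {
  if (eventType !== "session.status_idled") return null;
  const channel = metadata["slack_channel"];
  const threadTs = metadata["slack_thread_ts"];
  // No routing keys: treat the session as not created by this bridge.
  if (!channel || !threadTs) return null;
  return { channel, thread_ts: threadTs, text };
}
```

In this sketch the outbound leg depends only on the retrieved metadata, so a server restart between the mention and the webhook does not lose the reply target.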

## When the user asks to set this up, get it working, or debug it

1. **Invoke `/claude-api` first.** That skill loads the full Managed Agents API reference (agents, sessions, environments, events, webhooks, outcomes, multiagent, vaults, memory stores). Use it as the source of truth for any SDK call you write or edit. Don't guess field names.
2. **Read `./skill.md`** and walk the user through it step by step. It has the ordered checklist, every gotcha (scope vs event-subscription, `xoxb` vs `xapp`, workspace-scoped webhooks, retrieve-then-filter), and the debugging table.
3. **After the base bridge works, offer extensions.** Ask the user which (if any) they want. For agent-side changes, edit `agents/slack-assistant.md` and run a bare `ant apply --yes`, which publishes the edit as a new agent version. For session-side changes, edit `src/agent.ts`. Each new resource is one more file (`memory_stores/<name>.yaml`, `vaults/<name>.yaml`, another `agents/<name>.md`): `ant apply --yes agents environments memory_stores vaults` (name only the directories that exist) creates it and records it in `claude-lock.json`. Read its ID in `src/resources.ts` the same way the agent's ID is read.
   - **GitHub repo**: mount a repo into the session container (`resources: [{type: "github_repository", ...}]` on `sessions.create`)
   - **MCP tools**: e.g. Slack or GitHub MCP so the agent can act, not only reply (set `mcp_servers` + `mcp_toolset` in `agents/slack-assistant.md`, add a `vaults/<name>.yaml` for the credential, then pass `vault_ids` on the session; `ant apply` manages the vault file as of ant 1.34)
   - **Outcomes**: rubric-graded iterate loop (`user.define_outcome` event instead of `user.message`)
   - **Multiagent**: coordinator + subagent roster (`multiagent: {type: coordinator, agents: [./<other>.md]}` in `agents/slack-assistant.md`; `ant apply` resolves the path and pins the version)
   - **Memory store**: cross-session persistence (add `memory_stores/<name>.yaml`, apply it, then `resources: [{type: "memory_store", ...}]` on `sessions.create` with the store's ID from `claude-lock.json`)
   - **Custom tools**: host-side execution via `agent.custom_tool_use` / `user.custom_tool_result`

   Pull exact shapes from the `/claude-api` skill's `shared/managed-agents-*.md` docs.
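
The session-side extensions above (repo mount, memory store, vault credentials, outcomes) can be combined as in this sketch. Only `resources`, `vault_ids`, the two resource `type` values, and the two event names come from this file. The `Extensions` type and both helpers are hypothetical, and each resource's remaining fields are passed through untouched because their exact shapes live in the `/claude-api` docs.

```typescript
// Resource fields other than `type`; fill these in from the /claude-api docs.
type Fields = Record<string, unknown>;

// Hypothetical summary of the extensions the user picked.
interface Extensions {
  githubRepo?: Fields;
  memoryStore?: Fields; // should carry the store's ID from claude-lock.json
  vaultIds?: string[];
  useOutcome?: boolean;
}

interface SessionExtras {
  resources?: Fields[];
  vault_ids?: string[];
}

// Hypothetical helper: extra params to merge into the `sessions.create` call.
function sessionExtras(ext: Extensions): SessionExtras {
  const resources: Fields[] = [];
  // `type` goes last so caller-supplied fields cannot overwrite it.
  if (ext.githubRepo) resources.push({ ...ext.githubRepo, type: "github_repository" });
  if (ext.memoryStore) resources.push({ ...ext.memoryStore, type: "memory_store" });

  // Omit empty keys so the base bridge's request is unchanged by default.
  const extras: SessionExtras = {};
  if (resources.length > 0) extras.resources = resources;
  if (ext.vaultIds && ext.vaultIds.length > 0) extras.vault_ids = ext.vaultIds;
  return extras;
}

// Hypothetical helper: outcomes swap the event type that starts the work.
function kickoffEventType(ext: Extensions): "user.define_outcome" | "user.message" {
  return ext.useOutcome ? "user.define_outcome" : "user.message";
}
```

The repo mount and the memory store share one `resources` array, so adding the second extension should append to it rather than replace it.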

Run the server with `bun run dev`. Provision the agent by running `ant apply --yes agents environments` from this directory (ant 2.0 or later):

- **Arguments**: name the directories rather than `.`. Pass `--yes` because you have no terminal for the confirmation prompt, or `--dry-run` to show the plan first.
- **Effect**: it creates the agent and environment from `agents/slack-assistant.md` and `environments/slack-assistant.yaml` and records their IDs in `claude-lock.json`, which `src/resources.ts` reads. Re-runs push file edits onto the same resources.
- **Auth**: it needs `ant auth login` or an exported `ANTHROPIC_API_KEY`; it does not read `.env`.
- **`refusing to apply`**: a resource was changed or archived in the Console. Show the user the reason before reaching for `--force`.
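
These provisioning rules can be sketched as two small helpers. The flags, directory names, and the `refusing to apply` message come from this file; the helper names and the injected `exists` check are hypothetical and not part of the repo or the `ant` CLI.

```typescript
// Directories that may hold resource files in this project.
const RESOURCE_DIRS = ["agents", "environments", "memory_stores", "vaults"];

// Hypothetical helper: argv for `ant`, naming only directories that exist.
// `exists` is injected (e.g. a filesystem check) to keep the logic testable.
function applyArgs(mode: "plan" | "apply", exists: (dir: string) => boolean): string[] {
  const dirs = RESOURCE_DIRS.filter((dir) => exists(dir));
  if (dirs.length === 0) throw new Error("no resource directories found");
  // --dry-run shows the plan; --yes skips the confirmation prompt.
  const flag = mode === "plan" ? "--dry-run" : "--yes";
  return ["apply", flag, ...dirs];
}

// Hypothetical helper: true when the output should go to the user
// before anyone considers `--force`.
function needsUserReview(output: string): boolean {
  return output.includes("refusing to apply");
}
```

`applyArgs` never emits `--force`, which leaves that decision with the user once they have seen the reason.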
