# Slack × Claude Managed Agents

`@mention` a Claude [Managed Agent](https://platform.claude.com/docs/en/managed-agents/overview) in Slack and get the reply in-thread. The bridge is stateless: the session's `metadata` (`slack_channel`, `slack_thread_ts`) is the only routing state, so there is no database and no mapping table.

```
Slack @mention ──▶ /slack/events ──▶ sessions.create (+ metadata) ──▶ 204
                                                  │
                                Claude runs to idle on Anthropic infra
                                                  │
/managed-agents/webhook ◀── session.status_idled ◀┘
      │
      └──▶ sessions.retrieve → read metadata → chat.postMessage
```
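
A minimal sketch of that round trip, assuming only the two metadata keys named above. The types and the `toMetadata` / `toRoute` helpers are hypothetical names for illustration, not the code in `src/`.

```typescript
// Hypothetical shapes: only the fields this sketch reads.
type Mention = { channel: string; ts: string; thread_ts?: string };
type Metadata = Record<string, string>;
type Route = { channel: string; thread_ts: string };

// Inbound half (hypothetical helper): the metadata to store on the session.
function toMetadata(mention: Mention): Metadata {
  return {
    slack_channel: mention.channel,
    // Assumption: a top-level mention has no thread_ts, so its own ts roots the thread.
    slack_thread_ts: mention.thread_ts ?? mention.ts,
  };
}

// Outbound half (hypothetical helper): where to post, or null if either key is missing.
function toRoute(metadata: Metadata | null | undefined): Route | null {
  const channel = metadata?.slack_channel;
  const thread_ts = metadata?.slack_thread_ts;
  return channel && thread_ts ? { channel, thread_ts } : null;
}
```

A `null` route means the session did not start from a Slack mention, so the webhook handler can acknowledge the event and post nothing.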

## Quickstart

Needs [Bun](https://bun.sh/), the [`ant` CLI](https://platform.claude.com/docs/en/cli-sdks-libraries/cli/quickstart) 2.0 or later (`brew install anthropics/tap/ant`), a public HTTPS tunnel such as ngrok, and Anthropic auth: `ant auth login` once, or an API key from [platform.claude.com](https://platform.claude.com/). The guided setup also needs the `claude` CLI.

```bash
cd managed-agents/slack
bun install
claude "walk me through setting this up"   # reads skill.md and drives the rest
```

Claude walks you through the Slack app, the agent and webhook, the env vars, and `bun run dev` in an order that works. The order matters: Slack verifies the Request URL the moment you save it, so the server has to be running and reachable through the tunnel first.
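
That check is Slack's `url_verification` handshake: Slack posts a `challenge` string and expects it echoed back. A minimal sketch of the branch, assuming the request signature has already been checked. `handleSlackPayload`, `kickoff`, and the types are hypothetical, not the code in `src/slack-events.ts`.

```typescript
// Hypothetical shapes: only the fields this sketch reads.
type SlackEvent = { type: string };
type SlackPayload =
  | { type: "url_verification"; challenge: string }
  | { type: "event_callback"; event: SlackEvent };
type Reply = { status: number; body?: string };

// Hypothetical handler. `kickoff` stands in for whatever starts the session.
function handleSlackPayload(
  payload: SlackPayload,
  kickoff: (event: SlackEvent) => Promise<void>,
): Reply {
  // Sent when the Request URL is saved: echo the challenge as plain text.
  if (payload.type === "url_verification") {
    return { status: 200, body: payload.challenge };
  }
  if (payload.event.type === "app_mention") {
    // Fire and forget: not awaited, so a rejection has to be caught here.
    kickoff(payload.event).catch((err) => console.error("kickoff failed", err));
  }
  return { status: 204 };
}
```

Not awaiting `kickoff` keeps the acknowledgement fast. Slack expects a 2xx response within three seconds and retries the delivery otherwise.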

Or set it up by hand:

```bash
ant auth login                  # or export ANTHROPIC_API_KEY
ant apply agents environments   # creates the agent + environment, records their IDs in claude-lock.json
cp .env.example .env            # then follow the local dev checklist in skill.md for the Slack and webhook halves
bun run dev
```

[`ant apply`](https://platform.claude.com/docs/en/cli-sdks-libraries/cli/apply) reads the agent from [`agents/slack-assistant.md`](agents/slack-assistant.md), whose frontmatter is the configuration and whose prose is the system prompt, and the environment from [`environments/slack-assistant.yaml`](environments/slack-assistant.yaml). It shows the plan and creates both once you approve, and the bridge reads their IDs from the `claude-lock.json` it writes.

To change the agent (model, prompt, tools), edit its file and run a bare `ant apply`, which reconciles every file the lockfile tracks and publishes a new version of the same agent.

This repository ignores `claude-lock.json`, since every reader creates their own resources. In a project of your own, commit it.
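
The ID lookup prefers the lockfile and falls back to a `CLAUDE_*_ID` variable where the lockfile has no entry. A minimal sketch of that precedence, assuming the IDs have already been pulled out of `claude-lock.json` into a flat map. The map shape and the `resolveId` helper are hypothetical; the real lockfile schema and variable names are not shown here.

```typescript
// Assumption: both sources are flat string maps. This is not the lockfile schema.
type Lookup = Record<string, string | undefined>;

// Hypothetical helper: lockfile entry first, then the environment variable.
function resolveId(
  lockIds: Lookup,
  key: string,
  env: Lookup,
  envName: string,
): string {
  const id = lockIds[key] ?? env[envName];
  if (!id) {
    // Neither source has an ID: fail with a message naming both fixes.
    throw new Error(`No ID for ${key}: run "ant apply" or set ${envName}`);
  }
  return id;
}
```

With this order, a leftover environment variable cannot shadow the resource that `ant apply` recorded.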

## Files

| File | Purpose |
|---|---|
| `agents/slack-assistant.md`, `environments/slack-assistant.yaml` | The agent and its environment, as files for `ant apply` |
| `src/resources.ts` | Reads the agent and environment IDs from `claude-lock.json`, falling back to `CLAUDE_*_ID` where it has no entry |
| `src/main.ts` | Bun server and routes |
| `src/slack-events.ts` | Verifies the Slack request signature, answers `url_verification`, and kicks off the session fire-and-forget |
| `src/agent.ts` | `sessions.create` + `user.message` with routing metadata |
| `src/managed-agents-webhook.ts` | `beta.webhooks.unwrap` → filter by metadata → `chat.postMessage` |
| `skill.md` | Mental model, gotchas, setup checklist, debugging |
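
The signature check listed for `src/slack-events.ts` can be sketched as follows, assuming Slack's `v0` scheme: an HMAC-SHA256 over `v0:{timestamp}:{raw body}`, keyed with the app's signing secret. The `verifySlackSignature` name and its parameters are hypothetical, and the file itself may be organized differently.

```typescript
import { createHmac, timingSafeEqual } from "node:crypto";

// Hypothetical helper. `timestamp` and `signature` come from the
// X-Slack-Request-Timestamp and X-Slack-Signature headers.
function verifySlackSignature(
  signingSecret: string,
  timestamp: string,
  rawBody: string,
  signature: string,
  nowSec: number = Math.floor(Date.now() / 1000),
): boolean {
  // Reject timestamps more than five minutes off; the negation also rejects NaN.
  if (!(Math.abs(nowSec - Number(timestamp)) <= 300)) return false;

  const digest = createHmac("sha256", signingSecret)
    .update(`v0:${timestamp}:${rawBody}`)
    .digest("hex");
  const expected = Buffer.from(`v0=${digest}`);
  const received = Buffer.from(signature);

  // timingSafeEqual throws on unequal lengths, so compare lengths first.
  return expected.length === received.length && timingSafeEqual(expected, received);
}
```

Pass the body exactly as received. Parsing and re-serializing the JSON can change the bytes and break the match.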

Requires `@anthropic-ai/sdk` ≥ 1.0.0.
