# Setup tips & tricks: Slack × Claude Managed Agents webhook bridge

Things that aren't obvious from the docs and tend to cost debugging time.

---

## Mental model

### Two webhooks, one bridge

- **Slack → bridge** (`/slack/events`) fires on @mention. Payload carries `channel`, `ts`, `thread_ts`, `user`, `text`.
- **Anthropic → bridge** (`/managed-agents/webhook`) fires when a session idles (or terminates, if you subscribe to that too). Payload carries **only** the session ID.

Neither carries the agent's output. Both are *signals* with IDs.

### The webhook is a doorbell, not a delivery

Anthropic's `session.status_idled` payload is deliberately thin: `{type, id}`, where `id` is the session ID (not the top-level `event.id` used for dedupe). You follow up with `sessions.retrieve(id)` (metadata) and `sessions.events.list(id)` (output). Push the signal, pull the data.
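
A minimal sketch of the pull side. `SessionsApi`, `SessionEvent` and `pullSession` are hypothetical stand-ins, and the `agent.message` event type, its `content` shape, and oldest-first ordering are assumptions to check against the SDK. It skips the filtering and signature checks described under Gotchas.

```typescript
// Assumed event shape, not the SDK's type.
interface SessionEvent {
  type: string;
  content?: { type: string; text?: string }[];
}

// Hypothetical slice of the client: only the two calls this step needs.
interface SessionsApi {
  retrieve(id: string): Promise<{ metadata?: Record<string, string> }>;
  events: { list(id: string): AsyncIterable<SessionEvent> };
}

async function pullSession(sessions: SessionsApi, sessionId: string) {
  // First pull: where to reply.
  const session = await sessions.retrieve(sessionId);

  // Second pull: what to say. Assuming oldest-first order, the last
  // "agent.message" (assumed type name) overwrites earlier ones.
  let reply = "";
  for await (const event of sessions.events.list(sessionId)) {
    if (event.type !== "agent.message") continue;
    reply = (event.content ?? [])
      .filter((block) => block.type === "text")
      .map((block) => block.text ?? "")
      .join("");
  }
  return { metadata: session.metadata ?? {}, reply };
}
```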

### `metadata` is the entire routing state

On kickoff, set `metadata: {slack_channel, slack_thread_ts, slack_team}`. When the idle webhook arrives later with only a session ID, retrieve the session, read those keys back, and `chat.postMessage` to exactly the right thread. The bridge stores no routing state of its own, which is what makes it stateless.
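
A sketch of that round trip. The three metadata keys are the ones above; `SlackRoute`, `routeToMetadata` and `metadataToRoute` are hypothetical names.

```typescript
// Hypothetical type: the routing state kept in session metadata.
interface SlackRoute {
  channel: string;
  threadTs: string;
  team: string;
}

// Kickoff: turn the Slack event into session metadata.
function routeToMetadata(
  team: string,
  event: { channel: string; ts: string; thread_ts?: string },
): Record<string, string> {
  return {
    slack_channel: event.channel,
    // A top-level mention has no thread_ts, so its own ts starts the thread.
    slack_thread_ts: event.thread_ts ?? event.ts,
    slack_team: team,
  };
}

// Idle webhook: read the route back, or null if any key is missing.
function metadataToRoute(metadata?: Record<string, string>): SlackRoute | null {
  const { slack_channel, slack_thread_ts, slack_team } = metadata ?? {};
  if (!slack_channel || !slack_thread_ts || !slack_team) return null;
  return { channel: slack_channel, threadTs: slack_thread_ts, team: slack_team };
}
```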

### Slack's 3-second ack window

Slack retries any event that doesn't get a 2xx within 3 seconds. The bridge **must** return before the session finishes. So: verify the signature, dedupe on `event_id`, fire `kickoffAgentSession()` without awaiting it, and return 204 immediately.
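
A sketch of that sequence, using Slack's `v0` signing scheme (HMAC-SHA256 over `v0:<timestamp>:<raw body>`, sent in `X-Slack-Signature` and `X-Slack-Request-Timestamp`). `verifySlackSignature`, `handleSlackEvent` and the `kickoffAgentSession` signature are assumptions, and `url_verification` handling is left out.

```typescript
import { createHmac, timingSafeEqual } from "node:crypto";

const seenEventIds = new Set<string>();

// Hypothetical helper: checks freshness, then the HMAC in constant time.
function verifySlackSignature(
  secret: string,
  timestamp: string,
  rawBody: string,
  signature: string,
  nowSeconds: number,
): boolean {
  // Reject requests more than five minutes off; the negated form also rejects NaN.
  if (!(Math.abs(nowSeconds - Number(timestamp)) <= 300)) return false;
  const digest = createHmac("sha256", secret)
    .update(`v0:${timestamp}:${rawBody}`)
    .digest("hex");
  const expected = Buffer.from(`v0=${digest}`);
  const received = Buffer.from(signature);
  // timingSafeEqual throws on unequal lengths, so compare those first.
  return expected.length === received.length && timingSafeEqual(expected, received);
}

// Hypothetical handler: returns the HTTP status to send back to Slack.
function handleSlackEvent(
  req: { timestamp: string; signature: string; rawBody: string },
  secret: string,
  kickoffAgentSession: (event: unknown) => Promise<void>, // assumed signature
  nowSeconds = Math.floor(Date.now() / 1000),
): number {
  if (!verifySlackSignature(secret, req.timestamp, req.rawBody, req.signature, nowSeconds)) {
    return 401;
  }
  const body = JSON.parse(req.rawBody) as { event_id: string; event: unknown };
  if (seenEventIds.has(body.event_id)) return 204; // Slack retry: ack and drop
  seenEventIds.add(body.event_id);

  // Not awaited, so the ack goes out right away; the catch logs failures.
  kickoffAgentSession(body.event).catch((err) => console.error("kickoff failed", err));
  return 204;
}
```

Verify against the raw body string. Re-serializing parsed JSON can change the bytes and break the signature.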

---

## Gotchas

### Use a developer sandbox, not your company workspace

Slack's [Developer Program sandboxes](https://api.slack.com/developer-program/sandboxes) give you a free Enterprise Grid org to test in: admin rights, fake users/channels, no risk of installing a half-built bot into production. This is **not** the "agent quickstart". It's **Developer Program → Sandboxes**:

1. Join the [Slack Developer Program](https://api.slack.com/developer-program) → activate via email → accept ToS.
2. From the program dashboard: **Provision Sandbox** → pick empty or pre-loaded with fake users/channels → click again to confirm.
3. Finish setup from the email invite. You become Primary Org Owner. Name the org and create at least one workspace inside it.
4. Create your app against that sandbox workspace and develop normally.

### OAuth scope ≠ event subscription

Adding `app_mentions:read` under **OAuth & Permissions → Bot Token Scopes** grants *permission* to see mentions. It does **not** cause Slack to deliver them. You must *also* go to **Event Subscriptions**, toggle it **On**, set the Request URL, and add `app_mention` under "Subscribe to bot events." Two separate pages. Miss the second one and you get zero deliveries with no error anywhere.

### `xoxb-` vs `xapp-`: two tokens, two pages, easy to grab the wrong one

| Token | Prefix | Page | Used for |
|---|---|---|---|
| Bot User OAuth Token | `xoxb-` | OAuth & Permissions (after install) | `chat.postMessage`. **This is the one you want** |
| App-Level Token | `xapp-` | Basic Information → App-Level Tokens | Socket Mode WebSocket only |

`chat.postMessage` with an `xapp-` token fails with `invalid_auth`. The `xoxb-` token only exists after you've added at least one bot scope **and** clicked Install/Reinstall to Workspace.
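
One way to catch the mix-up at startup rather than on the first reply is a prefix check. `assertBotToken` is a hypothetical helper, and it assumes Slack token rotation is off (rotating tokens use a different prefix).

```typescript
// Hypothetical startup check; assumes a non-rotating bot token.
function assertBotToken(token: string | undefined): string {
  if (!token) throw new Error("SLACK_BOT_TOKEN is not set");
  if (token.startsWith("xapp-")) {
    throw new Error("SLACK_BOT_TOKEN is an App-Level Token; copy the xoxb- token instead");
  }
  if (!token.startsWith("xoxb-")) {
    throw new Error("SLACK_BOT_TOKEN does not look like a Bot User OAuth Token");
  }
  return token;
}
```

Call it once at boot, for example `assertBotToken(process.env.SLACK_BOT_TOKEN)`. It only checks the prefix, not whether Slack accepts the token.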

### Bridge must be running before you save the Request URL

Saving the Event Subscriptions URL triggers an immediate `url_verification` POST. If nothing is listening on the tunnel you get "Your URL didn't respond" and the URL won't save. Start `bun run dev` first, *then* paste the URL.
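
This POST is the one Slack request an empty 204 does not satisfy: Slack expects its `challenge` value echoed back. A minimal sketch, where `answerUrlVerification` is a hypothetical helper assumed to run after the signature check:

```typescript
// Hypothetical helper: a Response for the handshake, or null for normal events.
function answerUrlVerification(rawBody: string): Response | null {
  const body = JSON.parse(rawBody) as { type?: string; challenge?: string };
  if (body.type !== "url_verification") return null;
  // Echo the challenge as plain text so Slack marks the URL verified.
  return new Response(body.challenge ?? "", {
    status: 200,
    headers: { "Content-Type": "text/plain" },
  });
}
```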

### Anthropic webhooks are workspace-scoped

The endpoint you register in Console only receives events for sessions **in that same workspace**. If your Anthropic credentials are from workspace A but you registered the endpoint in workspace B: zero deliveries, silently. Match the workspace picker on the Webhooks page to the Workspace column on your API key, or to the workspace `ant auth login` signed you into.

### A workspace webhook fires for *every* session in the workspace

Not only yours. If the Anthropic workspace is shared with other agents, scripts, or teammates, **every** `session.status_idled` in that workspace hits your endpoint. Your handler has to filter:

- **Retrieve-then-filter, always first.** `sessions.retrieve(id)` → check for your `slack_channel` metadata key → bail with 204 if absent. Do this *before* `events.list()` or any other work. Otherwise unrelated sessions throw 404 deeper in the handler.
- **Catch 404/403 on `sessions.retrieve`.** Sessions created under other API keys in the same workspace aren't readable by yours.
- **For production, use a dedicated Anthropic workspace.** Each unrelated session costs one `retrieve()` call to discard it. A workspace that only contains this agent's sessions avoids that.
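
The first two rules can be sketched as one function. `AgentSession` and `loadOwnSession` are hypothetical, and it assumes errors from `sessions.retrieve` expose the HTTP code as a numeric `status` property.

```typescript
// Hypothetical minimal session type.
interface AgentSession {
  id: string;
  metadata?: Record<string, string>;
}

// Returns null for sessions to ignore; the caller answers 204 in that case.
async function loadOwnSession(
  retrieve: (id: string) => Promise<AgentSession>,
  sessionId: string,
): Promise<AgentSession | null> {
  let session: AgentSession;
  try {
    session = await retrieve(sessionId);
  } catch (err) {
    const code = (err as { status?: number }).status; // assumed error shape
    if (code === 404 || code === 403) return null; // not readable by this key
    throw err; // anything else should fail the delivery so it is retried
  }
  // Readable, but without our routing key it is someone else's session.
  return session.metadata?.slack_channel ? session : null;
}
```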

### The idle webhook only trusts routes it signed

`metadata` says where to reply, but it does not prove the session is the bridge's. Anyone with credentials for the same Anthropic workspace can start a session, on this same agent, with `slack_channel` and `slack_thread_ts` of their choosing. A handler that trusted those keys would post their text into your Slack channel with your bot token. Checking `session.agent.id` and `session.environment_id` is a useful first filter and nothing more, because agent IDs are not secrets.

So at kickoff `src/agent.ts` stores `slack_route_sig`, an HMAC over the session ID, channel, and thread, keyed by a secret derived from `SLACK_SIGNING_SECRET`, which never leaves the bridge. `src/managed-agents-webhook.ts` recomputes it and compares in constant time before posting anything.

- **The session ID is signed on purpose.** Metadata is readable by the same people who can forge it, so a signature over the route alone could be copied onto another session.
- **The signature is single-use.** Anyone with workspace credentials can still send another message to a signed session, and its next idle would post their text into the channel. So once the bridge has delivered, or decided it never will, it deletes `slack_route_sig` from the metadata, and later idles are refused. A retryable failure leaves the signature in place so the retry can still verify.
- **Local guards back up the delete.** The bridge also remembers delivered sessions in memory and takes a per-session lock right after verifying, because the remote delete can fail and two idle events for one session carry different event ids.
- **Routes expire.** The signed text includes an issued-at time, and a route older than 24 hours is refused, so a route whose delivery keeps failing does not stay valid indefinitely. An agent run longer than that loses its reply. Raise `MAX_AGE_SECONDS` in `src/route-signature.ts` if your runs take longer.

If you fork this, keep the verify call between the metadata read and the first Slack call, and keep the delete after the delivery. Rotating `SLACK_SIGNING_SECRET` invalidates the signatures of sessions still running, and their replies are dropped with a log line.

### Message text is untrusted input

The prompt is whatever a Slack user typed. The agent has the full toolset (`bash`, web fetch) with `always_allow`, in a sandbox with unrestricted egress, and nobody approves a step. `src/agent.ts` wraps the message in `<slack_message>` tags and the system prompt tells the agent that tagged text is data. That makes an injected instruction less likely to be followed, but it does not rule it out. Keep secrets out of the sandbox, scope any repo or MCP credentials you add to what a hostile message should be able to touch, and consider switching `environments/slack-assistant.yaml` to `limited` networking with an allowlist.
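
A sketch of the wrapping step. `wrapSlackMessage` is a hypothetical name, and escaping embedded tags is an addition here, not necessarily what `src/agent.ts` does. It stops a message from closing the wrapper early.

```typescript
// Hypothetical helper: mark user text as data for the system prompt to refer to.
function wrapSlackMessage(text: string): string {
  // Escape the "<" of any slack_message tag inside the text, opening or closing.
  const safe = text.replace(/<(\s*\/?\s*slack_message)/gi, "&lt;$1");
  return `<slack_message>\n${safe}\n</slack_message>`;
}
```

Slack already sends a typed `<` as `&lt;`, so the escape matters mostly if you decode message text before building the prompt.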

### `unwrap()` needs a plain header map

`client.beta.webhooks.unwrap(body, {headers})` wants `Record<string, string>`, not a fetch `Headers` object. Pass `Object.fromEntries(req.headers)`.
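
A small sketch of preparing both arguments from a fetch `Request`. `readWebhook` is a hypothetical helper, and it assumes the signature covers the raw body text.

```typescript
// Hypothetical helper: the two values unwrap() takes.
async function readWebhook(
  req: Request,
): Promise<{ body: string; headers: Record<string, string> }> {
  // Read the body as text, unparsed (assumed to be what gets signed).
  const body = await req.text();
  // Headers iterates as [name, value] pairs with lowercased names.
  return { body, headers: Object.fromEntries(req.headers) };
}
```

Then `const { body, headers } = await readWebhook(req)` feeds straight into `client.beta.webhooks.unwrap(body, {headers})`.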

### `event.id` is your idempotency key

Anthropic retries failed deliveries with the **same** top-level `event.id`. Slack retries with the same `event_id` inside the body. Dedupe on both, but mark an Anthropic id handled only after handling finishes. If the handler threw, the retry has to be processed or the reply is lost. A duplicate that arrives while the first attempt is still running gets a 503, not a 204: acking it would mark the event delivered while the outcome is still unknown. Return 2xx once you've either handled or ignored the event. Anything else triggers a retry, and ~20 consecutive failed Anthropic deliveries auto-disable your endpoint.
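
On the Anthropic side that means three states per id: unseen, in flight, handled. A single-process sketch, where `handleOnce`, the two sets, and the choice of 500 for a failure are assumptions:

```typescript
// Hypothetical in-memory state; one process only.
const handledIds = new Set<string>();
const inFlightIds = new Set<string>();

// Returns the HTTP status for this delivery attempt.
async function handleOnce(eventId: string, work: () => Promise<void>): Promise<number> {
  if (handledIds.has(eventId)) return 204; // finished earlier: ack the retry
  if (inFlightIds.has(eventId)) return 503; // outcome unknown: ask for a retry
  inFlightIds.add(eventId);
  try {
    await work();
    handledIds.add(eventId); // only after success
    return 204;
  } catch (err) {
    console.error("webhook handling failed", err);
    return 500; // id stays unhandled, so the retry runs work() again
  } finally {
    inFlightIds.delete(eventId);
  }
}
```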

### No approval surface, so tools are `always_allow`

`agents/slack-assistant.md` sets `permission_policy: {type: always_allow}` on the toolset. An `always_ask` tool idles the session with `stop_reason: requires_action`. The bridge reads the idle event's `stop_reason`, so instead of the half-finished preamble it posts a warning that the agent is waiting on an approval nobody can give. `budget_reached`, `refusal` and `retries_exhausted` get a warning too. Only `end_turn` posts the reply. If you add an approval flow (a Slack button that sends `user.tool_confirmation`), switch the risky tools back to `always_ask`.
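
A sketch of that branch. `messageForIdle` and the warning wording are hypothetical, and it assumes the stop reason has already been reduced to a plain string.

```typescript
// Hypothetical helper: the text to post for an idle session.
function messageForIdle(stopReason: string, reply: string): string {
  switch (stopReason) {
    case "end_turn":
      return reply; // the only case where the output is a finished answer
    case "requires_action":
      return ":warning: The agent is waiting on a tool approval nobody can give.";
    default:
      // budget_reached, refusal, retries_exhausted, and any unknown reason.
      return `:warning: The agent stopped without a reply (${stopReason}).`;
  }
}
```

Allow-listing `end_turn` means a stop reason you haven't seen yet produces a warning rather than a partial answer.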

---

## Local dev checklist

1. `ngrok http 3000` → note the public URL. Optionally set it as `BASE_URL` in `.env` so the startup log prints the two full webhook URLs.
2. `ant auth login` (or export `ANTHROPIC_API_KEY`), then `ant apply agents environments`. It creates the agent and environment and writes their IDs to `claude-lock.json`, which the bridge reads at startup. Nothing to paste into `.env` for them; `cp .env.example .env` for the Slack secrets below.
3. Slack app → **OAuth & Permissions** → Bot Token Scopes: `app_mentions:read`, `chat:write` (+ `im:history` for DMs) → **Install to Workspace** → copy `xoxb-…` → `SLACK_BOT_TOKEN`.
4. Slack app → **Basic Information** → copy **Signing Secret** → `SLACK_SIGNING_SECRET`.
5. Claude Console → **Manage → Webhooks**: `<url>/managed-agents/webhook`, subscribe `session.status_idled` + `session.status_terminated` → copy `whsec_…` → `ANTHROPIC_WEBHOOK_SIGNING_KEY`. **Same workspace as your Anthropic credentials.**
6. `bun run dev`. The server must be up *before* step 7.
7. Slack app → **Event Subscriptions** → On → Request URL `<url>/slack/events` → Verified ✓ → add bot event `app_mention` (+ `message.im` for DMs, and turn on **App Home → Messages Tab**) → **Save Changes** → reinstall if prompted.
8. In Slack: `/invite @your-bot` to a channel, then `@your-bot hello`.

### Debugging a silent failure

- **Nothing in the bridge log at all** → Slack isn't reaching you. Check `curl localhost:4040/api/requests/http` (ngrok's request log). No `/slack/events` POSTs = Event Subscriptions not saved, or Socket Mode is on.
- **`[agent] kickoff` logged but no reply** → ngrok log shows `/managed-agents/webhook` POSTs? If none: Anthropic workspace mismatch or endpoint not saved. If 401: `ANTHROPIC_WEBHOOK_SIGNING_KEY` mismatch. If the log shows `chat.postMessage failed`: `invalid_auth` means `SLACK_BOT_TOKEN` is wrong (check for `xapp-`), `missing_scope` means no `chat:write`.
- **`FATAL: no agent or environment ID`** → `ant apply agents environments` hasn't run in this directory yet, so there is no `claude-lock.json` beside `package.json`, or it stopped partway and the lockfile lacks one of the two (run it again and read its error). If you ran it from another directory, the lockfile is there instead: run it again from here.
- **`ant apply` fails with 409 on the environment** → environment names are unique per workspace and someone already created `quickstart-slack-assistant-env` there (an earlier run of this quickstart's old `agents/setup.sh`, usually). The environment is created first, so the agent was not created either. `ant apply` can't adopt an existing resource: change `name` in `environments/slack-assistant.yaml` and run `ant apply agents environments` again. To reuse the existing environment instead, delete `environments/slack-assistant.yaml`, set its ID as `CLAUDE_ENVIRONMENT_ID` in `.env`, and run `ant apply agents`.
- **The bot answers with an old prompt or model** → check the `Using agent ... (from ...)` line the bridge prints at startup. `from CLAUDE_AGENT_ID` means there is no `claude-lock.json` entry and an ID from `.env` or `.env.local` is in use (Bun loads both, and an older setup of this bridge wrote IDs there): run `ant apply agents environments` here, or delete the stale lines.
- **`chat.postMessage failed ... not_in_channel`** → `/invite @your-bot` to the channel first.
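
The first two checks can be scripted against ngrok's request log. A rough sketch: `diagnose` is hypothetical, and the `NgrokLog` field names are assumptions to confirm against what your ngrok version returns.

```typescript
// Assumed subset of the /api/requests/http response.
interface NgrokLog {
  requests: {
    request: { method: string; uri: string };
    response?: { status_code: number };
  }[];
}

// Hypothetical helper: walks the two hops in order and names the first broken one.
function diagnose(log: NgrokLog): string {
  const postsTo = (path: string) =>
    log.requests.filter((r) => r.request.method === "POST" && r.request.uri.startsWith(path));

  if (postsTo("/slack/events").length === 0) {
    return "Event Subscriptions not saved, or Socket Mode is on";
  }
  const webhooks = postsTo("/managed-agents/webhook");
  if (webhooks.length === 0) return "Anthropic workspace mismatch or endpoint not saved";
  if (webhooks.some((r) => r.response?.status_code === 401)) {
    return "ANTHROPIC_WEBHOOK_SIGNING_KEY mismatch";
  }
  return "Both webhooks arrived; check the bridge log for chat.postMessage errors";
}
```

Feed it the parsed JSON from `http://localhost:4040/api/requests/http`.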

---

## Production notes

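- Replace ngrok with a real deploy and point both webhook URLs (Slack and Console) at it. The bridge code doesn't change.
- Replace the in-memory `seenEventIds` Sets with Redis/DB for multi-instance idempotency. The in-memory delivered-session record and per-session lock need the same treatment.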
- For a distributed (multi-workspace) Slack app, swap the static `SLACK_BOT_TOKEN` for a per-team store keyed on `metadata.slack_team`, and add the Slack OAuth flow.
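- Each @mention starts a fresh session (no memory across turns). For threaded conversations, cache `thread_ts → session_id` and send follow-ups via `sessions.events.send` instead of `sessions.create`. The route signature is single-use, so each follow-up needs a fresh `slack_route_sig` and the session cleared from the delivered record, or its reply is refused.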
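
A sketch of the thread cache. `SessionOps` is a hypothetical wrapper around `sessions.create` and `sessions.events.send`, `continueThread` is a hypothetical name, and route signing is left out.

```typescript
// Hypothetical wrapper: create returns the new session ID.
interface SessionOps {
  create(text: string): Promise<string>;
  send(sessionId: string, text: string): Promise<void>;
}

// Caching the promise means two near-simultaneous mentions share one session.
const sessionByThread = new Map<string, Promise<string>>();

async function continueThread(
  ops: SessionOps,
  channel: string,
  threadTs: string,
  text: string,
): Promise<string> {
  const key = `${channel}:${threadTs}`; // ts is only unique within a channel
  const existing = sessionByThread.get(key);
  if (existing) {
    const sessionId = await existing;
    await ops.send(sessionId, text);
    return sessionId;
  }
  const created = ops.create(text);
  sessionByThread.set(key, created);
  try {
    return await created;
  } catch (err) {
    sessionByThread.delete(key); // let the next mention try again
    throw err;
  }
}
```

This cache is routing state, so the bridge is no longer stateless: a restart forgets every thread unless the map lives in a shared store.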
